<!-- BUILD_PLAN_TEMPLATE.md
     Claude reads this template when helping users create a new project's BUILD_PLAN.md.
     Each section includes guidance on what to fill in and notes on CI/CD compatibility. -->

<project_specification>
  <project_name>
    <!-- A short, descriptive name for the project.
         Example: "Canopy - Full-Featured Project Management Application" -->
  </project_name>

  <overview>
    <!-- Describe in 3-5 paragraphs:
         - What the application does and who it's for
         - Key user workflows and value proposition
         - High-level architecture choice (monorepo vs separate repos, monolith vs microservices)
         - How the frontend and backend communicate (e.g., a REST API whose base URL is
           supplied via an environment variable, or GraphQL)

         ARCHITECTURE NOTE: Structure the project as a monorepo with these directories:
           shared/          - Shared types/schemas (source of truth for the API contract)
           frontend/        - Client application
           backend/         - Server-side handlers
           infrastructure/  - IaC definitions (CDK, Terraform, etc.)

         CI/CD COMPATIBILITY:
         The existing pipeline natively supports:
           - React + Vite frontend (build output in dist/)
           - AWS Lambda + API Gateway backend
           - DynamoDB for persistence
           - CDK for infrastructure
         It deploys through two workflows:
           - deploy-preview.yml deploys the frontend to S3 + CloudFront
           - deploy-infrastructure.yml runs cdk deploy for backend resources

         If you choose a different stack (e.g., Next.js, PostgreSQL, ECS), note which
         workflows or IAM policies would need adjustment. -->
  </overview>

  <technology_stack>
    <frontend_application>
      <!-- List each choice on its own line:
           - Framework (React, Vue, Svelte, etc.)
           - Build tool (Vite, Next.js, etc.)
           - Styling (Tailwind CSS, CSS Modules, styled-components, etc.)
           - Routing library
           - State management approach
           - Key UI libraries (drag-and-drop, charts, date handling, icons, etc.) -->
    </frontend_application>

    <data_layer>
      <!-- List each choice on its own line:
           - Database (DynamoDB, PostgreSQL, etc.)
           - API style (REST via Lambda + API Gateway, GraphQL via AppSync, etc.)
           - API client approach (fetch, axios, React Query, Apollo, etc.)
           - Search strategy (server-side queries, client-side indexing, OpenSearch, etc.)
           - Shared contract mechanism (Zod schemas, TypeScript interfaces, OpenAPI, etc.)

           CI/CD NOTE: The default pipeline assumes Lambda + API Gateway + DynamoDB.
           Other databases (RDS, Aurora) require VPC configuration in CDK.
           Non-Lambda compute (ECS, App Runner) requires new deploy workflows. -->
    </data_layer>

    <build_output>
      <!-- Describe how each layer is built:
           - Frontend: e.g., "npm run build in frontend/ produces dist/"
           - Backend: e.g., "esbuild bundles Lambda handlers (handled by CDK)"
           - Infrastructure: e.g., "cdk synth produces CloudFormation template"

           CI/CD NOTE: deploy-preview.yml expects a dist/ folder from the frontend build.
           If your build output differs, update the find pattern in that workflow. -->
    </build_output>
  </technology_stack>

  <infrastructure>
    <cdk_stack>
      <!-- Define the AWS resources the CDK stack should create:
           - API Gateway (HTTP API or REST API)
           - Lambda functions (list handlers and their routes)
           - Database tables (DynamoDB tables, GSIs, or RDS instances)
           - S3 buckets (if needed beyond the preview bucket)
           - IAM roles and policies
           - Any other AWS resources

           The agent will write this as infrastructure/lib/{project}-stack.ts.
           Include enough detail for the agent to implement the full stack. -->
    </cdk_stack>

    <cdk_testing>
      <!-- Describe what CDK tests should verify:
           - Resource counts (e.g., "stack creates 1 HTTP API, 5 Lambda functions")
           - Resource properties (e.g., "Lambda runtime is nodejs20.x")
           - IAM policy assertions

           Tests go in infrastructure/test/ and use aws-cdk-lib/assertions. -->
    </cdk_testing>

    <database_design>
      <!-- For DynamoDB: describe table name, partition key, sort key, GSIs.
           For SQL databases: describe tables, columns, relationships, indexes.
           Include access patterns — how will data be queried?

           DynamoDB SINGLE-TABLE TIP: If using single-table design, define the
           PK/SK patterns for each entity (e.g., PK=PROJECT#id, SK=ISSUE#id). -->
    </database_design>
  </infrastructure>

  <api_contract>
    <!-- Define the shared types/schemas that both frontend and backend use.
         This is the most important section for preventing API contract mismatches
         between the frontend and backend.

         Include:
         - Directory structure for shared/ package
         - Schema definitions for each entity (fields, types, validation rules)
         - Request/response types for each API endpoint
         - Endpoint route map (method, path, request type, response type)

         Example structure:
           shared/
             src/
               schemas/
                 project.ts    - ProjectSchema, CreateProjectRequest, etc.
                 issue.ts      - IssueSchema, CreateIssueRequest, etc.
               types.ts        - Re-exports all types
               index.ts        - Package entry point -->
  </api_contract>

  <core_data_entities>
    <!-- Define each entity the application manages. For each entity include:
         - Field names and types
         - Required vs optional fields
         - Relationships to other entities
         - Default values
         - Validation rules

         Be thorough — the agent uses this to generate schemas, database access
         patterns, API handlers, and UI forms. -->
  </core_data_entities>

  <pages_and_interfaces>
    <!-- Describe every page/view in the application. For each page include:
         - Layout structure (header, sidebar, main content areas)
         - Components and their behavior
         - User interactions (click, drag, keyboard shortcuts)
         - Empty states
         - Loading states
         - Error states

         Be specific about UI behavior — the agent builds exactly what you describe.
         Vague descriptions produce vague UIs. -->
  </pages_and_interfaces>

  <core_functionality>
    <!-- Describe the key features and workflows. Group by domain area.
         For each feature include:
         - What the user can do
         - What happens on the backend
         - Edge cases to handle
         - How it integrates with other features -->
  </core_functionality>

  <aesthetic_guidelines>
    <!-- Define the visual design system:
         - Color palette (primary, background, text, status colors with hex values)
         - Typography (font families, sizes, line heights)
         - Spacing scale
         - Border radii and shadows
         - Component styling (buttons, inputs, cards, modals, badges)
         - Animation and transition guidelines
         - Icon style
         - Accessibility requirements (contrast ratios, keyboard navigation, ARIA)

         TIP: Be specific with hex values and pixel sizes. The agent follows exact
         specifications more reliably than vague descriptions like "modern" or "clean". -->
  </aesthetic_guidelines>

  <final_integration_test>
    <!-- Define 8-12 end-to-end user scenarios that exercise the full application.
         Each scenario should include:
         - Description of the workflow
         - Step-by-step actions
         - Expected outcomes at each step

         These become the agent's acceptance criteria and guide test writing. -->
  </final_integration_test>

  <success_criteria>
    <!-- Define what "done" looks like across dimensions:
         - Functionality: which features must work
         - User experience: responsiveness, transitions, feedback
         - Technical quality: TypeScript strict mode, no console errors, tests pass
         - Visual design: adherence to aesthetic guidelines
         - Build: clean build with no warnings -->
  </success_criteria>

  <build_output>
    <!-- Specify the build command and output:
         - Build command (e.g., "npm run build")
         - Output directory (e.g., "dist/")
         - What the output should contain (index.html, JS bundles, assets)

         CI/CD NOTE: deploy-preview.yml looks for dist/ in workspace subdirectories.
         If your output directory is different, note it here; the find pattern in
         that workflow must also be updated to match. -->
  </build_output>

  <key_implementation_notes>
    <!-- Capture important technical decisions and constraints:
         - Critical implementation paths the agent should follow
         - Recommended implementation order (which layers to build first)
         - Monorepo structure and build dependencies
         - Performance considerations
         - Testing strategy (unit, integration, e2e; which tools to use)

         AGENT BUILD ORDER: The agent builds in phases:
           Phase 1: Shared types + Frontend scaffold (React + Vite + Tailwind)
           Phase 2a: CDK infrastructure + stub Lambda handlers → commit & push
           Phase 2b: Wait for CI/CD deployment, then implement full handlers
           Phase 3: Wire VITE_API_URL into frontend, connect to live API
           Phase 4: Polish UI, write tests, final commit

         Your implementation notes should align with this phased approach. -->
  </key_implementation_notes>

  <sample_data>
    <!-- Provide realistic sample data the agent should seed into the application.
         This helps with testing and makes demos look realistic.
         Include sample values for each entity type. -->
  </sample_data>
</project_specification>
