# Debugging Guide for Autonomous Development

This guide describes a systematic process for finding and fixing bugs. Return to it whenever you are stuck.

## Core Principle: Think First, Act Second

**ALWAYS use the Think tool before attempting to solve any problem.** Thinking is not overhead; it is an investment that prevents one rushed fix from causing cascading failures.

## The Systematic Debugging Framework

### Step 1: Stop and Analyze (Use Think Tool)
```
[Think]: "I'm encountering [specific issue]. Let me analyze:
- Expected behavior: [what should happen]
- Actual behavior: [what is happening]
- Hypothesis: [possible root causes]
- Debug strategy: [investigation steps]"
```

### Step 2: Root Cause Analysis

#### A. Reproduce Consistently
- Can you trigger the issue reliably?
- What are the EXACT steps?
- Record the reproduction steps in `claude-progress.txt`
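
One way to answer "can I trigger it reliably?" is to repeat the steps and count failures. This is a minimal sketch, assuming the steps can be wrapped in a synchronous function that throws when the bug appears; `measureReproduction` and the "stale cache" bug are hypothetical.

```javascript
// Assumption: `steps` performs the exact reproduction steps synchronously
// and throws when the bug appears. All names here are hypothetical.
function measureReproduction(steps, runs = 20) {
  const messages = new Map(); // error message -> number of occurrences
  let failures = 0;
  for (let i = 0; i < runs; i++) {
    try {
      steps();
    } catch (err) {
      failures++;
      messages.set(err.message, (messages.get(err.message) ?? 0) + 1);
    }
  }
  return { runs, failures, messages };
}

// Hypothetical intermittent bug: fails on every fourth call
let calls = 0;
const report = measureReproduction(() => {
  calls++;
  if (calls % 4 === 0) throw new Error('stale cache');
});
console.log(`[Repro] ${report.failures}/${report.runs} runs failed`); // [Repro] 5/20 runs failed
```

A failure count below the run count suggests hidden state or timing, and more than one distinct message may mean more than one bug.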

#### B. Isolate the Problem Domain
- Is it a frontend, backend, or integration issue?
- Which specific component or file is involved?
- Which commit was the last working state? (`git log --oneline`)

#### C. Trace the Data Flow
```javascript
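// Log each stage: the first wrong value points to the faulty step
// (param1, param2, intermediateResult, finalResult stand for your own variables)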
console.log('[Component/Function] Input:', { param1, param2 });
console.log('[Component/Function] Processing:', intermediateResult);
console.log('[Component/Function] Output:', finalResult);
```
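
When data passes through several functions, a small wrapper can add the input and output logs without editing each function body. The sketch below assumes synchronous functions; `traced`, `parse`, and `total` are hypothetical names, and the bug in `parse` is deliberate.

```javascript
// Hypothetical helper: wraps a synchronous function with input/output logs
function traced(label, fn) {
  return (...args) => {
    console.log(`[${label}] Input:`, args);
    const result = fn(...args);
    console.log(`[${label}] Output:`, result);
    return result;
  };
}

// Deliberate bug: split() yields strings, which are never converted to numbers
const parse = traced('parse', (text) => text.split(','));
const total = traced('total', (values) => values.reduce((sum, v) => sum + v, 0));

const buggyTotal = total(parse('1,2,3')); // '0123' instead of 6
```

The symptom appears in `total`, but the trace shows `parse` already returning strings, so the fix belongs there.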

### Step 3: Debugging by Problem Type

#### Frontend Issues
- Component not rendering:
  ```javascript
  // Place at the top of the component body; no output means it never rendered
  console.log('[ComponentName] Rendering with props:', props);
  console.log('[ComponentName] Current state:', state);
  ```
- State not updating:
  - Check that updates create new objects instead of mutating existing state
  - Verify the `useEffect` dependency array lists every value the effect reads
  - Look for code paths that never call the state setter
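
The mutation check matters because React's `useState` compares the previous and next value with `Object.is` and can skip the re-render when they are identical. This minimal sketch shows the comparison in plain JavaScript, without React; the two helper functions and the `items` shape are assumptions for illustration.

```javascript
// Hypothetical updater that mutates and returns the same object
function addByMutation(prev, item) {
  prev.items.push(item);
  return prev;
}

// Hypothetical updater that copies both the object and the nested array
function addImmutably(prev, item) {
  return { ...prev, items: [...prev.items, item] };
}

const before = { items: ['a'] };
const mutated = addByMutation(before, 'b');
const copied = addImmutably(before, 'c');

console.log(Object.is(before, mutated)); // true: looks unchanged
console.log(Object.is(before, copied)); // false: detected as a change
```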

#### Backend Issues
- API not responding:
  ```javascript
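  // Place first in the handler; no output means the request never reached it
  console.log('[Endpoint] Request received:', {
    method: req.method,
    url: req.url,
    body: req.body, // may be undefined unless body-parsing middleware ran
    headers: req.headers // may contain credentials; remove this log after debugging
  });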
  ```
- Database operations failing:
  - Log each query and its parameters before execution
  - Check that the database connection is open
  - Verify that data types match the schema
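
The query log and the type check can be combined in one place. This is a rough sketch that assumes a hypothetical `users` table with simple column types and a `run(sql, params)` function standing in for whichever database driver the project uses; placeholder syntax varies by driver.

```javascript
// Assumption: hypothetical schema mapping column names to typeof results
const userSchema = { id: 'number', email: 'string', active: 'boolean' };

// Returns one message per column whose JavaScript type differs from the schema
function findTypeMismatches(row, schema) {
  return Object.entries(schema)
    .filter(([column, type]) => typeof row[column] !== type)
    .map(([column, type]) => `${column}: expected ${type}, got ${typeof row[column]}`);
}

// Assumption: `run` is a stand-in for the real driver's query call
function insertUser(run, row) {
  const problems = findTypeMismatches(row, userSchema);
  if (problems.length > 0) throw new TypeError(problems.join('; '));

  const sql = 'INSERT INTO users (id, email, active) VALUES (?, ?, ?)';
  const params = [row.id, row.email, row.active];
  console.log('[insertUser] Executing:', { sql, params });
  return run(sql, params);
}

// An id taken from a URL or form field often arrives as a string
const badRow = { id: '42', email: 'a@example.com', active: true };
console.log(findTypeMismatches(badRow, userSchema)); // [ 'id: expected number, got string' ]
```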

#### Integration Issues
- Frontend can't reach backend:
  - Check the CORS configuration
  - Verify ports (frontend: `<frontend_port>`, backend: `<backend_port>`)
  - Test the endpoint with `curl` first to rule out browser-side causes
  - Check the browser DevTools Network tab for the exact error
- Data not displaying:
  - Log the API response in the frontend
  - Check that the data structure matches what the component expects
  - Verify that async operations complete before their results are read
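
The "data not displaying" checks can be sketched as one function that logs the raw response, awaits the body, and fails loudly on an unexpected shape. It assumes a fetch-style response object (`ok`, `status`, `text()`); `readList`, the `users` key, and the stub response are hypothetical.

```javascript
// Hypothetical helper: expects a JSON body with an array under `key`
async function readList(response, key) {
  const raw = await response.text(); // read as text so non-JSON bodies are logged too
  console.log('[readList] Response:', { status: response.status, raw });
  if (!response.ok) throw new Error(`HTTP ${response.status}`);

  const data = JSON.parse(raw);
  if (!Array.isArray(data?.[key])) {
    const keys = Object.keys(data ?? {}).join(', ');
    throw new Error(`Expected "${key}" to be an array, got keys: ${keys}`);
  }
  return data[key];
}

// Assumption: stub standing in for a fetch() response with extra nesting
const stub = { ok: true, status: 200, text: async () => '{"data":{"users":[]}}' };
readList(stub, 'users').catch((err) => console.log('[readList] Failed:', err.message));
```

In real code the call would look like `await readList(await fetch(url), 'users')`.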

### Step 4: The `console.log` Strategy

#### Effective Logging
```javascript
// GOOD: Descriptive with context
console.log('[VirtualFileSystem.writeFile] Starting:', {
  path: filePath,
  contentLength: content.length,
  mode: this.mode
});

// BAD: No context
console.log('here');
console.log(data);
```

#### Where to Place Logs
1. Function entry points (inputs)
2. Before conditionals (decision data)
3. After transformations (results)
4. Before returns (outputs)
5. In catch blocks (errors)
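
All five placements can appear in a single function. In this minimal sketch, `readLimit` and the `limit` field are hypothetical, and the numbered comments refer to the list items.

```javascript
// Hypothetical function: reads an integer `limit` from a JSON string
function readLimit(raw) {
  console.log('[readLimit] Input:', { raw }); // 1. entry point
  try {
    const config = JSON.parse(raw);
    console.log('[readLimit] Parsed:', config); // 3. after a transformation

    console.log('[readLimit] Deciding on:', { limit: config.limit }); // 2. before a conditional
    const limit = Number.isInteger(config.limit) ? config.limit : null;

    console.log('[readLimit] Output:', limit); // 4. before the return
    return limit;
  } catch (err) {
    console.error('[readLimit] Failed:', { raw, message: err.message }); // 5. catch block
    throw err; // rethrow so logging does not hide the failure
  }
}

readLimit('{"limit":10}'); // returns 10
```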

### Step 5: Common Issues and Solutions

#### "Cannot read property of undefined"
- Add existence checks
- Log the object before accessing
- Check async timing
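
A short sketch of these checks, assuming a hypothetical `user` object with an optional `address` and a hypothetical async `loadUser`:

```javascript
// Hypothetical accessor: logs the object, then guards each property access
function cityOf(user) {
  console.log('[cityOf] user:', user);
  return user?.address?.city ?? 'unknown';
}

// Assumption: stands in for any asynchronous data source
async function loadUser() {
  return { address: { city: 'Oslo' } };
}

console.log(cityOf({})); // unknown

// Timing bug: without await, the value is a Promise with no `address`
const pending = loadUser();
console.log(pending.address); // undefined

loadUser().then((user) => console.log(cityOf(user))); // Oslo
```

Optional chaining stops the crash but would also hide the missing `await`, so read the log before settling on a guard.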

#### "Port already in use"
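- Run `lsof -i :<backend_port>` to find the process holding the port
- Stop it with `kill <PID>`, or use `pkill -f "node server"` (this stops every process whose command line matches)
- Restart the server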
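
Node reports this condition with the `EADDRINUSE` error code, so a script can probe the port before restarting. This is a minimal sketch using the built-in `net` module; `isPortFree` is a hypothetical helper, and it assumes the server listens on the loopback interface.

```javascript
const net = require('net');

// Hypothetical helper: tries to bind the port, then releases it
// Assumption: only 127.0.0.1 is probed
function isPortFree(port) {
  return new Promise((resolve, reject) => {
    const probe = net.createServer();
    probe.once('error', (err) => {
      if (err.code === 'EADDRINUSE') resolve(false);
      else reject(err); // a different problem, such as missing permissions
    });
    probe.listen(port, '127.0.0.1', () => probe.close(() => resolve(true)));
  });
}

// Demo: port 0 asks the OS for any free port, which `blocker` then occupies
const blocker = net.createServer();
blocker.listen(0, '127.0.0.1', async () => {
  console.log('[isPortFree]', await isPortFree(blocker.address().port)); // false
  blocker.close();
});
```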

#### "CORS blocked"
- Check that the backend CORS middleware runs before the route handlers
- Verify allowed origins include `http://localhost:<frontend_port>`
- Check that preflight `OPTIONS` requests receive a successful response with CORS headers
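
The sketch below shows roughly what those checks look for. It assumes an Express-style `(req, res, next)` middleware signature; `createCors`, the `FRONTEND_PORT` environment variable, and the allowed methods and headers are assumptions, and a project may well use a CORS library instead.

```javascript
// Hypothetical middleware factory; assumes the (req, res, next) signature
function createCors(allowedOrigins) {
  return (req, res, next) => {
    const origin = req.headers.origin;
    res.setHeader('Vary', 'Origin'); // the response depends on the Origin header

    if (allowedOrigins.includes(origin)) {
      res.setHeader('Access-Control-Allow-Origin', origin);

      if (req.method === 'OPTIONS') {
        // Answer the preflight here; assumed method and header lists
        res.setHeader('Access-Control-Allow-Methods', 'GET, POST, PUT, DELETE');
        res.setHeader('Access-Control-Allow-Headers', 'Content-Type, Authorization');
        res.statusCode = 204;
        res.end();
        return;
      }
    } else if (origin) {
      console.log('[cors] Origin not allowed:', origin);
    }
    next();
  };
}

// Assumption: FRONTEND_PORT holds the value of <frontend_port>
const cors = createCors([`http://localhost:${process.env.FRONTEND_PORT}`]);
```

Origins must match exactly in scheme, host, and port, so `localhost` and `127.0.0.1` count as different origins.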

#### React Errors
- "Too many re-renders":
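  - Check for state setters called during render (e.g. `onClick={setOpen(true)}` instead of `onClick={() => setOpen(true)}`)
  - Verify `useEffect` dependencies
  - Look for unconditional state updates
- "Invalid hook call":
  - Ensure hooks are called at the top level of the component
  - Check for hooks inside conditions or loops
  - Verify the call is inside a function component or a custom hook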
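
Hooks must run unconditionally because React matches them to stored state by call order. The toy model below is not React's implementation; `toyUseState`, `slots`, and `render` are hypothetical stand-ins that only illustrate how a skipped call shifts the slots. React normally detects the changed hook count and throws instead.

```javascript
// Assumption: toy model in which hook state is stored by call index
const slots = [];
let cursor = 0;

function toyUseState(initial) {
  const index = cursor++;
  if (!(index in slots)) slots[index] = initial; // first render stores the value
  return slots[index];
}

function render(showBio) {
  cursor = 0; // every render starts again from the first slot
  const bio = showBio ? toyUseState('bio text') : null; // BAD: conditional hook
  const count = toyUseState(0);
  return { bio, count };
}

const first = render(true);
const second = render(false);
console.log(first); // { bio: 'bio text', count: 0 }
console.log(second); // { bio: null, count: 'bio text' }
```

On the second render `count` reads the slot that belonged to `bio`. Calling both hooks every time and applying the condition to the result avoids the shift.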

### Step 6: The 15-Minute Rule

If stuck for 15 minutes:
1. **Think tool checkpoint**:
   ```
   [Think]: "I've tried X, Y, Z. Let me reconsider:
   - Assumptions I'm making?
   - What haven't I checked?
   - Can I simplify the problem?
   - Should I try a different approach?"
   ```

2. **Git checkpoint**:
   ```bash
   git status   # review what will be staged first
   git add .
   git commit -m "WIP: Debugging [issue]"
   ```

3. **Alternative approach**:
   - Can the feature be implemented differently?
   - Is there a simpler solution?
   - Can you work around the issue temporarily?

### Step 7: Verification After Fixes

Never assume a fix worked:
1. Remove or comment out debug logs
2. Re-run the exact reproduction steps for the issue
3. Test related functionality
4. Check for side effects
5. Run integration tests
6. Commit the working solution
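
For the first step, a quick scan can catch leftover logs. This sketch assumes debug logs follow the `console.log('[Label] ...')` convention used in this guide; `findDebugLogs` is a hypothetical line-based helper, so it does not recognize block comments.

```javascript
// Assumption: debug logs start their message with a "[Label]" prefix
const DEBUG_LOG = /console\.log\(\s*['"`]\[/;

// Hypothetical helper: returns 1-based line numbers of active debug logs
function findDebugLogs(source) {
  return source
    .split('\n')
    .map((text, index) => ({ line: index + 1, text: text.trim() }))
    .filter(({ text }) => !text.startsWith('//') && DEBUG_LOG.test(text))
    .map(({ line }) => line);
}

const sample = [
  'function save(x) {',
  "  console.log('[save] Input:', x);",
  "  // console.log('[save] old log');",
  '  return x;',
  '}'
].join('\n');

console.log(findDebugLogs(sample)); // [ 2 ]
```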

## Anti-Patterns to Avoid

- ❌ **Making multiple changes at once**: change one thing, test, repeat
- ❌ **Ignoring error messages**: read the FULL stack trace
- ❌ **Assuming without verifying**: always confirm with logs or tests
- ❌ **Fixing symptoms, not causes**: ask "why" until you find the root cause
- ❌ **Skipping git commits**: commit working states before risky changes

## Remember

- Every bug is solvable with systematic investigation
- Thinking time is not wasted time
- `console.log` calls are your friends: use them liberally while debugging
- Git is your safety net: commit often
- When truly stuck, simplify the problem

Return to this guide whenever you feel stuck or frustrated. The systematic approach will guide you to the solution.
