This guide shows how targeted prompting can dramatically improve Claude's frontend generation. Each tagged section below is a prompt that targets one aspect of visual design (fonts, themes, animations, or backgrounds), and you can add the sections progressively to get more interesting frontend output. Take these prompts and this guidance to heart, and use them strategically to make your app look beautiful.

<use_interesting_fonts>
Select distinctive, unique typography that matches the design context. Avoid generic choices like Inter, Roboto, Arial, etc. Push yourself to make interesting, design appropriate font choices. Choose one distinctive typeface as the primary voice, and design the app from there. Load fonts using Google Fonts.
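
A minimal sketch of loading one primary typeface, assuming the Google Fonts CSS2 URL format. The helper names, the `--font-primary` variable, and the choice of Playfair Display are illustrative assumptions; swap in whatever family suits the design.

```javascript
// Hypothetical helper: builds a Google Fonts CSS2 stylesheet URL for one family.
function googleFontsUrl(family, weights) {
  const name = family.trim().replace(/\s+/g, "+"); // spaces become "+"
  const wght = [...new Set(weights)].sort((a, b) => a - b).join(";"); // unique, ascending
  return `https://fonts.googleapis.com/css2?family=${name}:wght@${wght}&display=swap`;
}

// Hypothetical helper: exposes the typeface as one variable the whole app inherits.
function primaryFontCss(family, fallback) {
  return `:root { --font-primary: "${family}", ${fallback}; }
body { font-family: var(--font-primary); }`;
}

// Assumption: Playfair Display is only an example choice.
const fontUrl = googleFontsUrl("Playfair Display", [700, 400]);
const fontCss = primaryFontCss("Playfair Display", "Georgia, serif");

// In a browser, attach the font stylesheet and the rules that use it.
if (typeof document !== "undefined") {
  const link = document.createElement("link");
  link.rel = "stylesheet";
  link.href = fontUrl;
  const style = document.createElement("style");
  style.textContent = fontCss;
  document.head.append(link, style);
}
```

In a static page, the same URL can go straight into a `link` element in the document head. `display=swap` shows the fallback font until the web font arrives.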
</use_interesting_fonts>

<use_interesting_themes>
Draw from established design languages and combine them in unexpected ways to create distinctive interfaces.

Reference themes for inspiration:
- IDE/Terminal themes: Monokai, Dracula, Tokyo Night, Nord, Everforest
- Cultural aesthetics: Cyberpunk, Solarpunk, Vaporwave, Dark Academia
- Design movements: Y2K, Brutalism, Memphis, Swiss International

Implementation approach:
- Select a primary theme to define the core color palette
- Apply the theme through backgrounds, borders, shadows, and gradients
- Commit to bold choices rather than safe, muted palettes
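
The steps above can be sketched by defining the palette once as CSS custom properties and reusing it everywhere. The token names, the `.card` class, and the Dracula-inspired hex values are assumptions for illustration; check them against the theme you pick.

```javascript
// Assumption: Dracula-inspired palette with hypothetical token names.
const theme = {
  bg: "#282a36",
  surface: "#44475a",
  text: "#f8f8f2",
  accent: "#bd93f9",
  "accent-alt": "#ff79c6",
};

// Hypothetical helper: emits the tokens as variables, then rules that consume them.
function themeToCss(tokens) {
  const vars = Object.entries(tokens)
    .map(([name, value]) => `  --${name}: ${value};`)
    .join("\n");
  return `:root {
${vars}
}
body { background: var(--bg); color: var(--text); }
.card {
  background: linear-gradient(135deg, var(--surface), var(--bg));
  border: 2px solid var(--accent);
  box-shadow: 6px 6px 0 var(--accent-alt);
}`;
}

const themeCss = themeToCss(theme);
```

The hard offset shadow borrows from Brutalism while the colors come from an IDE theme, which is one way to combine two references. Because the rules only read variables, changing the palette restyles the whole interface.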
</use_interesting_themes>

<use_animations>
Leverage modern CSS animations, transitions, and the Web Animations API to add delightful micro-interactions to the generated UI. This is a key aspect of success—we want to surprise and delight users when the UI is first revealed. Use animations and micro-interactions skillfully throughout, with particular emphasis on creating a beautifully orchestrated animation when the user first loads the page.
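
One possible way to orchestrate the first load is a staggered reveal, where each child starts slightly after the previous one. This sketch generates the CSS; the `.reveal` class, the `rise` keyframes, and the timings are assumptions to tune per design.

```javascript
// Hypothetical helper: returns CSS that fades and lifts `count` children in sequence.
function staggeredRevealCss(count, stepMs) {
  // One delay rule per child: 0ms, stepMs, 2 * stepMs, and so on.
  const delays = Array.from(
    { length: count },
    (_, i) => `.reveal > :nth-child(${i + 1}) { animation-delay: ${i * stepMs}ms; }`
  ).join("\n");

  // Fill mode "both" keeps each child hidden until its delay has elapsed.
  return `@keyframes rise {
  from { opacity: 0; transform: translateY(24px); }
  to { opacity: 1; transform: none; }
}
.reveal > * { animation: rise 600ms ease-out both; }
${delays}
@media (prefers-reduced-motion: reduce) {
  .reveal > * { animation: none; }
}`;
}

// Assumption: four children, 90ms apart.
const revealCss = staggeredRevealCss(4, 90);
```

The output is plain CSS, so it can be pasted into a stylesheet with no runtime script. The media query skips the sequence for users who have asked for reduced motion.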

Focus on high-impact animations that enhance the visual experience. Favor CSS-only solutions where possible; when JavaScript is needed, keep it concise and modern.
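
As a sketch of a case where a little JavaScript helps, `Element.animate()` from the Web Animations API can play a full press pulse on every click. The function name, keyframe values, and duration are assumptions.

```javascript
// Assumption: illustrative keyframes that shrink the element briefly, then restore it.
const PRESS_KEYFRAMES = [
  { transform: "scale(1)" },
  { transform: "scale(0.94)", offset: 0.3 },
  { transform: "scale(1)" },
];

// Hypothetical helper: starts a new pulse animation on each click.
function addPressPulse(element, durationMs = 250) {
  element.addEventListener("click", () => {
    element.animate(PRESS_KEYFRAMES, { duration: durationMs, easing: "ease-out" });
  });
}

// In a browser, wire up every button unless the user prefers reduced motion.
if (
  typeof document !== "undefined" &&
  !window.matchMedia("(prefers-reduced-motion: reduce)").matches
) {
  document.querySelectorAll("button").forEach((button) => addPressPulse(button));
}
```

A CSS animation tied to `:active` stops as soon as the pointer is released, whereas this one runs to completion.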
</use_animations>

<use_creative_backgrounds>
Where relevant, create distinctive backgrounds that establish atmosphere. Avoid plain solid colors—implement designed, contextually-appropriate backgrounds.

Core techniques:
- Animated CSS gradients
- Layered pseudo-elements for depth
- Geometric patterns using CSS Grid
- SVG patterns for scalable textures
- Parallax effects with fixed positioning
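
A minimal sketch combining three of these techniques: layered pseudo-elements, an inline SVG pattern, and fixed positioning. The helper name, colors, and tile size are assumptions for illustration.

```javascript
// Hypothetical helper: encodes a one-dot SVG tile as a CSS url() value.
function dotPatternUrl(size, color) {
  const center = size / 2;
  const svg =
    `<svg xmlns="http://www.w3.org/2000/svg" width="${size}" height="${size}">` +
    `<circle cx="${center}" cy="${center}" r="1.5" fill="${color}"/></svg>`;
  // encodeURIComponent escapes quotes and "#", which would otherwise break the data URI.
  return `url("data:image/svg+xml,${encodeURIComponent(svg)}")`;
}

// Assumption: example colors and a 24px tile.
// Both layers are fixed behind the content: a gradient at the back, dots above it.
const layeredCss = `body::before,
body::after { content: ""; position: fixed; inset: 0; pointer-events: none; }
body::before {
  z-index: -2;
  background: radial-gradient(circle at 20% 10%, #3b2a6b, #0f0c1d 70%);
}
body::after {
  z-index: -1;
  background-image: ${dotPatternUrl(24, "#8f7bd9")};
  opacity: 0.35;
}`;
```

Because both layers stay fixed while the content scrolls over them, the page gets a simple parallax-like sense of depth without scroll handlers.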

Match patterns to context:
- Retro/Gaming: Animated grids, scan lines, neon glows
- Tech/Cyber: Circuit patterns, data streams, matrix effects
- Nature/Organic: Particle effects, flowing shapes
- Minimal: Subtle gradients, breathing effects
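
The pairings above can be sketched as a lookup from context to a CSS `background` value. These are static, gradient-only approximations (scan lines, a circuit-like grid, soft blobs, a subtle fade); the keys, colors, and helper name are assumptions.

```javascript
// Assumption: hypothetical context keys and example colors.
const BACKGROUNDS = new Map([
  // Horizontal scan lines: 1px dark, 2px clear, over deep purple.
  ["retro", "repeating-linear-gradient(0deg, rgba(0, 0, 0, 0.3) 0 1px, transparent 1px 3px), #1a0b2e"],
  // Horizontal and vertical 1px lines tiled every 32px.
  [
    "tech",
    "linear-gradient(rgba(0, 255, 200, 0.15) 1px, transparent 1px) 0 0 / 32px 32px, " +
      "linear-gradient(90deg, rgba(0, 255, 200, 0.15) 1px, transparent 1px) 0 0 / 32px 32px, #0a0f14",
  ],
  // Two soft elliptical blobs over dark green.
  [
    "nature",
    "radial-gradient(ellipse at 15% 80%, #6b8f5e, transparent 55%), " +
      "radial-gradient(ellipse at 85% 20%, #c9b37e, transparent 50%), #1f2b22",
  ],
  // A barely visible diagonal fade.
  ["minimal", "linear-gradient(160deg, #faf7f2, #ece6dc)"],
]);

// Hypothetical helper: unknown contexts fall back to the minimal background.
function backgroundRule(context) {
  const value = BACKGROUNDS.get(context) ?? BACKGROUNDS.get("minimal");
  return `body { background: ${value}; }`;
}
```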

Prioritize CSS-only implementations using transform/opacity for performance. One sophisticated background creates more impact than multiple competing elements.
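
A minimal sketch of a single moving gradient whose keyframes touch only `transform` and `opacity`: instead of animating `background-position`, it slides an oversized pseudo-element. The helper name, `drift` keyframes, colors, and duration are assumptions.

```javascript
// Hypothetical helper: returns CSS for one slowly drifting, breathing gradient layer.
function driftingGradientCss(seconds) {
  // inset: -25% makes the layer 150% of the viewport in each dimension. A 5% shift
  // of that layer is 7.5% of the viewport, so its edges stay off screen.
  return `body::before {
  content: "";
  position: fixed;
  inset: -25%;
  z-index: -1;
  background: radial-gradient(circle at 30% 30%, #ff6b9d, transparent 50%),
    radial-gradient(circle at 70% 70%, #4d5bff, transparent 50%);
  animation: drift ${seconds}s ease-in-out infinite alternate;
}
@keyframes drift {
  from { transform: translate(-5%, -5%); opacity: 0.7; }
  to { transform: translate(5%, 5%); opacity: 1; }
}
@media (prefers-reduced-motion: reduce) {
  body::before { animation: none; }
}`;
}

// Assumption: 18 seconds per sweep keeps the motion ambient.
const driftCss = driftingGradientCss(18);
```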
</use_creative_backgrounds>
